Claude Academy
Quiz 1 of 1 · Model Context Protocol: Advanced Topics
Assessment on MCP concepts
Quiz · 8 min

Core MCP features
  Sampling
  Sampling walkthrough
  Log and progress notifications
  Notifications walkthrough
  Roots
  Roots walkthrough

Transports and communication
  JSON message types
  The STDIO transport
  The StreamableHTTP transport
  StreamableHTTP in depth
  State and the StreamableHTTP transport

Assessment and next steps
  Assessment on MCP concepts · Quiz
  Completion badge