MCP (Model Context Protocol) clients and servers communicate by exchanging JSON messages. Knowing the message types, and which side sends each one, is essential for working with MCP, especially when you use a transport such as streamable HTTP.

Message Format

All MCP communication happens through JSON messages that follow the JSON-RPC 2.0 format. Each message type serves a specific purpose, such as calling a tool, listing available resources, or notifying the other side about an event.

Here's a typical example: when Claude needs to call a tool provided by an MCP server, the client sends a "Call Tool Request" message. The server processes this request, runs the tool, and responds with a "Call Tool Result" message containing the output.
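
A minimal sketch of that exchange shows what the two messages can look like as JSON. The tools/call method and the content array follow the MCP schema, while the "add" tool, its arguments, and the handleCallTool function are hypothetical stand-ins for a real server.

```typescript
// Client -> server: a Call Tool Request.
// Assumption: the "add" tool and its arguments are made up for this sketch.
const callToolRequest = {
  jsonrpc: "2.0",
  id: 1,
  method: "tools/call",
  params: { name: "add", arguments: { a: 2, b: 3 } },
};

// Hypothetical server logic: parse the request, run the tool, and
// serialize a Call Tool Result that reuses the request's id.
function handleCallTool(wire: string): string {
  const req = JSON.parse(wire);
  const { a, b } = req.params.arguments;
  return JSON.stringify({
    jsonrpc: "2.0",
    id: req.id,
    result: { content: [{ type: "text", text: String(a + b) }] },
  });
}

// Server -> client: the reply, parsed back into an object.
const callToolResult = JSON.parse(handleCallTool(JSON.stringify(callToolRequest)));
console.log(callToolResult.result.content[0].text); // prints 5
```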

MCP Specification

The complete list of message types is defined in the official MCP specification repository on GitHub. This specification is separate from the SDK repositories (such as the Python and TypeScript SDKs) and is the authoritative source for how MCP should work.

The message types are written in TypeScript for convenience. The definitions are not executed as code; TypeScript simply offers a clear way to describe data structures and their types.
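
As a rough illustration, here is a simplified description of a tool call in that style. It is a trimmed sketch rather than the specification's exact definition, and the SimpleCallToolRequest and isCallToolRequest names are hypothetical.

```typescript
// Assumption: a simplified shape, not the exact definition from the spec.
interface SimpleCallToolRequest {
  method: "tools/call";
  params: {
    name: string; // which tool to run
    arguments?: Record<string, unknown>; // optional tool input
  };
}

// Interfaces are erased at runtime, so incoming JSON needs its own check.
// This hypothetical guard only inspects the method and the tool name.
function isCallToolRequest(value: unknown): value is SimpleCallToolRequest {
  if (typeof value !== "object" || value === null) return false;
  const msg = value as { method?: unknown; params?: { name?: unknown } };
  return msg.method === "tools/call" && typeof msg.params?.name === "string";
}

const incoming: unknown = JSON.parse('{"method":"tools/call","params":{"name":"add"}}');
console.log(isCallToolRequest(incoming)); // prints true
```

The interface only documents the shape of the JSON, so an implementation in any language can follow it.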

Message Categories

MCP messages fall into two main categories:

Request-Result Messages

These messages come in pairs. One side sends a request and expects the matching result back (or an error response if the request fails):

  • Call Tool Request → Call Tool Result
  • List Prompts Request → List Prompts Result
  • Read Resource Request → Read Resource Result
  • Initialize Request → Initialize Result
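
In JSON-RPC, the two halves of a pair are linked by a shared id, so replies can arrive in any order. The sketch below shows one way a sender might track this; the createRequest and matchResponse helpers and the resource URI are hypothetical.

```typescript
// Requests still waiting for a reply, keyed by id.
const pending = new Map<number, string>();
let nextId = 1;

// Hypothetical helper: build a request and remember its id.
function createRequest(method: string, params?: Record<string, unknown>) {
  const id = nextId++;
  pending.set(id, method);
  return { jsonrpc: "2.0", id, method, params };
}

// Hypothetical helper: return the method a reply belongs to and clear it.
// Returns undefined if no request with that id is waiting.
function matchResponse(reply: { id: number }): string | undefined {
  const method = pending.get(reply.id);
  pending.delete(reply.id);
  return method;
}

const listPrompts = createRequest("prompts/list");
// Assumption: this URI is a placeholder.
const readResource = createRequest("resources/read", { uri: "file:///example.txt" });

// The second request is answered first; the ids keep the pairs straight.
const firstMatched = matchResponse({ id: readResource.id });
const secondMatched = matchResponse({ id: listPrompts.id });
console.log(firstMatched, secondMatched); // prints resources/read prompts/list
```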

Notification Messages

These are one-way messages that report an event. The receiver does not send a response:

  • Progress Notification - Updates on long-running operations
  • Logging Message Notification - Log messages from the server
  • Tool List Changed Notification - Sent when the list of available tools changes
  • Resource Updated Notification - Sent when a resource is modified
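
On the wire, a notification has a method but no id, which is how the receiver knows not to reply. A minimal sketch of these four notifications follows. The method names follow the MCP schema, while the parameter values and the classify helper are illustrative assumptions.

```typescript
type RpcMessage = { jsonrpc: "2.0"; id?: number | string; method?: string; params?: object };

// Assumption: the token, log text, and URI are placeholder values.
const notifications: RpcMessage[] = [
  {
    jsonrpc: "2.0",
    method: "notifications/progress",
    params: { progressToken: "job-1", progress: 50, total: 100 },
  },
  {
    jsonrpc: "2.0",
    method: "notifications/message",
    params: { level: "info", data: "Tool started" },
  },
  { jsonrpc: "2.0", method: "notifications/tools/list_changed" },
  {
    jsonrpc: "2.0",
    method: "notifications/resources/updated",
    params: { uri: "file:///example.txt" },
  },
];

// Hypothetical helper: no method means a response, method plus id means
// a request, and method without id means a notification.
function classify(msg: RpcMessage): "request" | "notification" | "response" {
  if (msg.method === undefined) return "response";
  return msg.id === undefined ? "notification" : "request";
}

console.log(notifications.every((msg) => classify(msg) === "notification")); // prints true
```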

Client vs Server Messages

The MCP specification also organizes messages by who sends them:

Client messages include requests that clients send to servers (like tool calls), notifications from the client, and results that answer server requests.

Server messages include requests that servers send to clients, notifications from the server, and results that answer client requests.
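
One way to picture this split is a lookup from method name to sender. The lists below are a partial sample that should be checked against the specification version you target, and allowedSenders is a hypothetical helper.

```typescript
// Partial lists for illustration, not the full set in the spec.
const clientMethods = [
  "initialize",
  "tools/call",
  "prompts/list",
  "resources/read",
  "notifications/initialized",
];

const serverMethods = [
  "sampling/createMessage", // server asks the client for a model completion
  "roots/list", // server asks the client for its roots
  "notifications/message",
  "notifications/tools/list_changed",
  "notifications/resources/updated",
];

// Hypothetical helper: report which side(s) list the given method.
function allowedSenders(method: string): string[] {
  const senders: string[] = [];
  if (clientMethods.includes(method)) senders.push("client");
  if (serverMethods.includes(method)) senders.push("server");
  return senders;
}

console.log(allowedSenders("notifications/tools/list_changed").join(", ")); // prints server
```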

Why This Matters

The fact that servers can send their own requests and notifications to clients matters most when you compare transports. Some transports limit which messages can flow in which direction. With streamable HTTP, for example, only the client opens HTTP requests, so the server can send requests and notifications only over an open Server-Sent Events (SSE) stream.
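
A toy model can make the constraint concrete. It assumes a simplified view of streamable HTTP in which clients send messages by POST, server responses travel back in the HTTP reply, and anything the server initiates needs an open Server-Sent Events (SSE) stream. The canDeliver function is hypothetical and not part of any SDK.

```typescript
type Sender = "client" | "server";
type MessageKind = "request" | "response" | "notification";

// Hypothetical, simplified model of message delivery over streamable HTTP.
function canDeliver(sender: Sender, kind: MessageKind, sseStreamOpen: boolean): boolean {
  // The client can always start a new HTTP POST.
  if (sender === "client") return true;
  // A server response rides back on the reply to the client's POST.
  if (kind === "response") return true;
  // Server-initiated requests and notifications need an open SSE stream.
  return sseStreamOpen;
}

console.log(canDeliver("server", "notification", false)); // prints false
console.log(canDeliver("server", "notification", true)); // prints true
```

In this model, a server with no open stream can still answer tool calls, but its progress and logging notifications have no way to reach the client.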

The key insight is that MCP is a bidirectional protocol: both clients and servers can initiate messages. When you choose a transport, check that it can carry every message type your use case needs, in both directions.