Logging and progress notifications take only a few lines of code, but they noticeably improve the experience of working with MCP servers. They show users what's happening during long-running operations instead of leaving them to wonder whether something has broken.

When Claude calls a tool that takes time to complete, such as one that researches a topic or processes data, users typically see nothing until the operation finishes. This is frustrating because they can't tell whether the tool is still working or has stalled.

With logging and progress notifications in place, users get real-time feedback while the operation runs. A client can show it as progress bars, status messages, or detailed logs.

How It Works

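In the Python MCP SDK, logging and progress notifications work through a Context object. When a tool function declares a parameter annotated with the Context type, the SDK injects it automatically on each call. The object provides methods for sending messages back to the client while the tool is still running. In this example, the server name and the bodies of do_research and generate_report are hypothetical placeholders for your own logic.

python
from mcp.server.fastmcp import Context, FastMCP
from pydantic import Field

mcp = FastMCP("research-server")  # Hypothetical server name

# Hypothetical stand-ins: replace with real research and reporting logic
async def do_research(topic: str) -> list[str]:
    return [f"Source about {topic}"]

async def generate_report(sources: list[str]) -> str:
    return "\n".join(sources)

@mcp.tool(
    name="research",
    description="Research a given topic"
)
async def research(
    topic: str = Field(description="Topic to research"),
    *,
    context: Context  # Injected by the SDK because of the type annotation
) -> str:
    await context.info("About to do research...")
    await context.report_progress(20, 100)  # 20 out of 100
    sources = await do_research(topic)

    await context.info("Writing report...")
    await context.report_progress(70, 100)  # 70 out of 100
    results = await generate_report(sources)

    return results

if __name__ == "__main__":
    mcp.run(transport="stdio")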

The two key methods are both async, so you need to await them:

  • context.info() - Sends an info-level log message to the client
  • context.report_progress() - Sends the current progress value and, optionally, the total

Client-Side Implementation

On the client side, you need to set up callback functions to handle these notifications. The server emits these messages, but it's up to your client application to decide how to present them to users.

python
async def logging_callback(params: LoggingMessageNotificationParams):
    print(params.data)

async def print_progress_callback(
    progress: float, total: float | None, message: str | None
):
    if total is not None:
        percentage = (progress / total) * 100
        print(f"Progress: {progress}/{total} ({percentage:.1f}%)")
    else:
        print(f"Progress: {progress}")

async def run():
    async with stdio_client(server_params) as (read, write):
        async with ClientSession(
            read,
            write,
            logging_callback=logging_callback
        ) as session:
            await session.initialize()

            await session.call_tool(
                name="add",
                arguments={"a": 1, "b": 3},
                progress_callback=print_progress_callback,
            )

You provide the logging callback when creating the client session, and the progress callback on each individual tool call. One handler receives every log message for the session, while progress is tied to a specific request, so each call can display its progress differently.

Presentation Options

How you present these notifications depends on your application type:

  • CLI applications - Print messages and progress to the terminal
  • Web applications - Use WebSockets, server-sent events, or polling to push updates to the browser
  • Desktop applications - Update progress bars and status displays in your UI

Handling these notifications is optional. You can ignore them, show only certain types, or present them however suits your application. They don't change a tool's result; they only help users follow what's happening during long-running operations.
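
One way to show only certain types is to filter log messages by severity. The sketch below uses the eight syslog-style levels that the MCP specification defines. LogParams is a hypothetical stand-in for LoggingMessageNotificationParams that keeps only the level and data fields, and make_logging_callback is a hypothetical helper.

```python
import asyncio
from collections.abc import Callable
from dataclasses import dataclass
from typing import Any

# MCP log levels, ordered from least to most severe
LEVELS = ["debug", "info", "notice", "warning", "error", "critical", "alert", "emergency"]


@dataclass
class LogParams:
    """Hypothetical stand-in for LoggingMessageNotificationParams."""

    level: str
    data: Any


def make_logging_callback(min_level: str, show: Callable[[str], None] = print):
    """Hypothetical helper: build a callback that drops messages below min_level."""
    threshold = LEVELS.index(min_level)

    async def callback(params: LogParams) -> None:
        if LEVELS.index(params.level) >= threshold:
            show(f"[{params.level}] {params.data}")

    return callback


async def demo() -> list[str]:
    shown: list[str] = []
    callback = make_logging_callback("warning", shown.append)
    await callback(LogParams("info", "About to do research..."))  # Dropped
    await callback(LogParams("error", "Source unavailable"))      # Shown
    return shown


print(asyncio.run(demo()))  # ['[error] Source unavailable']
```

The returned function can be passed as logging_callback when you create the session. Because the filtering happens in the client, it works no matter which levels the server chooses to send.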