Claude Academy
Lesson 4 of 11 · Model Context Protocol: Advanced Topics
Notifications walkthrough
Lesson 4 · 15 min

Core MCP features
  Sampling
  Sampling walkthrough
  Log and progress notifications
  Notifications walkthrough
  Roots
  Roots walkthrough

Transports and communication
  JSON message types
  The STDIO transport
  The StreamableHTTP transport
  StreamableHTTP in depth
  State and the StreamableHTTP transport

Assessment and next steps
  Assessment on MCP concepts · Quiz
  Completion badge