Roots are how an MCP client tells an MCP server which files and folders on your local machine it may work with. Think of them as a permission system that says "Hey, MCP server, you can access these files", but they do more than grant permission: they also give Claude a starting point for finding those files.

The Problem Roots Solve

Without roots, you'd run into a common issue. Imagine you have an MCP server with a video conversion tool that takes a file path and converts an MP4 file to MOV format.

[Figure: Diagram titled "If roots didn't exist...". An MCP server exposes a convert_video tool that converts a .mp4 video file to .mov and requires a path to a video file on the local machine.]

When a user asks Claude to "convert biking.mp4 to mov format", Claude would call the tool with just the filename. But here's the problem: the tool needs a path, and Claude has no way to search your entire file system to find where that file actually lives.

[Figure: A chat where the user says "Convert biking.mp4 to mov format", next to a local filesystem tree with Movies, Documents, and Photos folders. biking.mp4 is highlighted deep inside Movies/Sports, a location Claude can't see.]

Your file system might be complex, with files scattered across many directories. The user knows biking.mp4 is somewhere under their Movies folder, but Claude doesn't have that context.
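
A minimal sketch of this failure, assuming a stand-in convert_video that only checks the path and does no real conversion. The temporary folder layout and the message strings are hypothetical, and the sketch assumes there is no biking.mp4 in the server's working directory.

```python
import tempfile
from pathlib import Path


def convert_video(path: str) -> str:
    """Hypothetical stand-in: checks the input and reports the output name."""
    # A bare filename is interpreted relative to the current working directory.
    source = Path(path)
    if not source.is_file():
        return f"Error: file not found: {path}"
    return f"Would write {source.with_suffix('.mov').name}"


with tempfile.TemporaryDirectory() as home:
    # Recreate the Movies/Sports/biking.mp4 layout in a throwaway folder.
    video = Path(home) / "Movies" / "Sports" / "biking.mp4"
    video.parent.mkdir(parents=True)
    video.touch()

    bare_result = convert_video("biking.mp4")
    full_result = convert_video(str(video))

print(bare_result)  # Error: file not found: biking.mp4
print(full_result)  # Would write biking.mov
```

The file exists in both cases. Only the call with the full path can reach it.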

You could solve this by requiring users to always provide full paths, but that's not very user-friendly. Nobody wants to type out complete file paths every time.

Roots in Action

Here's how the workflow changes with roots, assuming the server exposes list_roots and read_dir tools alongside the conversion tool:

  1. User asks to convert a video file
  2. Claude calls list_roots to see what directories it can access
  3. Claude calls read_dir on accessible directories to find the file
  4. Once found, Claude calls the conversion tool with the full path

This happens automatically, so users can still just say "convert biking.mp4" without providing a full path.
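
The four steps can be sketched in plain Python (3.9+). In practice Claude decides which directories to open, one tool call at a time; here a hypothetical find_file helper stands in for that with a breadth-first search. The bodies of list_roots, read_dir, and convert_video, along with the APPROVED_ROOTS list, are assumptions for illustration.

```python
import tempfile
from collections import deque
from pathlib import Path
from typing import Optional

APPROVED_ROOTS: list[Path] = []  # Hypothetical: normally supplied by the client.


def list_roots() -> list[Path]:
    """Step 2: report which directories are accessible."""
    return list(APPROVED_ROOTS)


def read_dir(path: Path) -> list[Path]:
    """Step 3: list the entries of a single directory."""
    return sorted(path.iterdir())


def convert_video(path: Path) -> str:
    """Step 4: hypothetical stand-in that does no real conversion."""
    return f"Converted {path.name} to {path.with_suffix('.mov').name}"


def find_file(name: str) -> Optional[Path]:
    """Hypothetical helper: breadth-first search starting from the roots."""
    pending = deque(list_roots())
    while pending:
        for entry in read_dir(pending.popleft()):
            if entry.is_symlink():
                continue  # Skip links so the search can't wander out of a root.
            if entry.is_dir():
                pending.append(entry)
            elif entry.name == name:
                return entry
    return None


with tempfile.TemporaryDirectory() as home:
    video = Path(home) / "Movies" / "Sports" / "biking.mp4"
    video.parent.mkdir(parents=True)
    video.touch()
    APPROVED_ROOTS.append(Path(home) / "Movies")

    # Step 1: the user supplies only a filename.
    found = find_file("biking.mp4")
    missing = find_file("skiing.mp4")
    message = convert_video(found) if found else "File not found in any root"

print(message)  # Converted biking.mp4 to biking.mov
```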

Security and Boundaries

Roots also provide security by defining a boundary. If you only grant access to your Desktop folder, an MCP server that enforces its roots will refuse to touch files in other locations like Documents or Downloads.

When Claude tries to access a file outside the approved roots, the tool returns an error, and Claude can tell the user that the file isn't accessible under the current server configuration.
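
A minimal sketch of that behavior (Python 3.9+), assuming a hypothetical read_text_tool with Desktop as its only root. The returned dictionary has the shape of an MCP tool result (a content list plus an isError flag), and the wording of the error is made up.

```python
import tempfile
from pathlib import Path


def read_text_tool(path: str, roots: list[Path]) -> dict:
    """Hypothetical tool: reads a text file only if it lies inside a root."""
    target = Path(path).resolve()
    if not any(target.is_relative_to(root.resolve()) for root in roots):
        # Error result: a readable message in content plus the isError flag.
        return {
            "content": [
                {
                    "type": "text",
                    "text": f"{target.name} is outside the folders this server can access.",
                }
            ],
            "isError": True,
        }
    return {
        "content": [{"type": "text", "text": target.read_text()}],
        "isError": False,
    }


with tempfile.TemporaryDirectory() as home:
    desktop = Path(home) / "Desktop"
    documents = Path(home) / "Documents"
    desktop.mkdir()
    documents.mkdir()
    (desktop / "notes.txt").write_text("hello")
    (documents / "private.txt").write_text("secret")

    allowed = read_text_tool(str(desktop / "notes.txt"), [desktop])
    denied = read_text_tool(str(documents / "private.txt"), [desktop])

print(allowed["content"][0]["text"])  # hello
print(denied["content"][0]["text"])   # private.txt is outside the folders this server can access.
```

A descriptive error message matters here: it gives Claude something concrete to relay to the user instead of a generic failure.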

Implementation Details

The MCP SDK doesn't enforce root restrictions automatically, so you need to implement the check in your server yourself. A typical pattern is to create a helper function like is_path_allowed() that:

  • Takes a requested file path
  • Gets the list of approved roots
  • Checks if the requested path falls within one of those roots
  • Returns true/false for access permission
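
One possible version of that helper, sketched with only the standard library (Python 3.9+). MCP describes roots as file:// URIs, so the sketch converts them to paths first. Passing the URIs in as an argument is an assumption to keep the example self-contained (a real server would request them from the client), and root_uri_to_path is a hypothetical name.

```python
import tempfile
from pathlib import Path
from urllib.parse import urlparse
from urllib.request import url2pathname


def root_uri_to_path(uri: str) -> Path:
    """Hypothetical helper: turn a file:// URI into an absolute local path."""
    return Path(url2pathname(urlparse(uri).path)).resolve()


def is_path_allowed(requested_path: str, root_uris: list[str]) -> bool:
    """Return True if requested_path falls within one of the approved roots."""
    # resolve() collapses ".." segments and follows symlinks before comparing.
    target = Path(requested_path).resolve()
    roots = [root_uri_to_path(uri) for uri in root_uris]
    # is_relative_to() compares whole path components, not raw string prefixes.
    return any(target.is_relative_to(root) for root in roots)


with tempfile.TemporaryDirectory() as home:
    movies = Path(home) / "Movies"
    movies.mkdir()
    uris = [movies.as_uri()]  # Assumption: Movies is the only approved root.

    inside = is_path_allowed(str(movies / "Sports" / "biking.mp4"), uris)
    escaped = is_path_allowed(str(movies / ".." / "Documents" / "a.txt"), uris)
    sibling = is_path_allowed(str(Path(home) / "Movies-old" / "b.mp4"), uris)

print(inside, escaped, sibling)  # True False False
```

Resolving the path first blocks ".." tricks, and comparing components keeps a sibling folder like Movies-old from passing as part of Movies, which a plain string prefix check would allow.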

You then call this function at the start of every tool that accesses files or directories, before performing the actual file operation.
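
Since one forgotten check leaves a hole, you could wrap the call in a decorator. This is a sketch (Python 3.9+), not an SDK feature: within_roots and APPROVED_ROOTS are hypothetical names, and it assumes each tool takes the path as its first argument.

```python
import functools
import tempfile
from pathlib import Path

APPROVED_ROOTS: list[Path] = []  # Hypothetical: normally supplied by the client.


def is_path_allowed(path: Path) -> bool:
    """Return True if the resolved path lies inside an approved root."""
    target = path.resolve()
    return any(target.is_relative_to(root.resolve()) for root in APPROVED_ROOTS)


def within_roots(tool):
    """Hypothetical decorator: run the root check before the tool body."""
    @functools.wraps(tool)
    def wrapper(path: str, *args, **kwargs):
        target = Path(path).resolve()
        if not is_path_allowed(target):
            raise PermissionError(f"Access denied: {target.name} is outside the roots")
        # Hand the tool the resolved path, the same one that was checked.
        return tool(target, *args, **kwargs)
    return wrapper


@within_roots
def read_dir(path: Path) -> list[str]:
    """List entry names in a directory."""
    return sorted(entry.name for entry in path.iterdir())


with tempfile.TemporaryDirectory() as home:
    movies = Path(home) / "Movies"
    documents = Path(home) / "Documents"
    (movies / "Sports").mkdir(parents=True)
    documents.mkdir()
    APPROVED_ROOTS.append(movies)

    listing = read_dir(str(movies))
    try:
        read_dir(str(documents))
        error = None
    except PermissionError as exc:
        error = str(exc)

print(listing)  # ['Sports']
print(error)    # Access denied: Documents is outside the roots
```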

Key Benefits

  • User-friendly - Users don't need to provide full file paths
  • Focused search - Claude only looks in approved directories, making file discovery faster
  • Security - When enforced by the server, roots prevent accidental access to sensitive files outside approved areas
  • Flexibility - You can expose roots to Claude through tools or inject them directly into prompts
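
Injecting roots into a prompt can be as simple as listing them in the text, which saves Claude a list_roots call. A minimal sketch follows; build_prompt, the prompt wording, and the example paths are all hypothetical.

```python
def build_prompt(user_request: str, roots: list[str]) -> str:
    """Hypothetical helper: prepend the approved directories to the request."""
    if roots:
        listing = "\n".join(f"- {root}" for root in roots)
        context = f"You can access files in these directories:\n{listing}"
    else:
        context = "You have no access to local directories."
    return f"{context}\n\nUser request: {user_request}"


# Example paths are made up for illustration.
prompt = build_prompt(
    "convert biking.mp4 to mov format",
    ["/home/user/Movies", "/home/user/Desktop"],
)
print(prompt)
```

The prompt only informs Claude where to look; the server's tools still need their own path check. Injected roots can also go stale if the approved list changes mid-conversation, whereas a tool call fetches the current list.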

Roots make MCP servers both more useful and more secure: they give Claude the context it needs to find files, and they define clear boundaries that your server can enforce around what Claude may access.