Claude Academy
Lesson 6 of 11 · Model Context Protocol: Advanced Topics
Roots walkthrough
Lesson 6 · 15 min
Previous lesson: Roots
Next lesson: JSON message types
Core MCP features
  Sampling
  Sampling walkthrough
  Log and progress notifications
  Notifications walkthrough
  Roots
  Roots walkthrough

Transports and communication
  JSON message types
  The STDIO transport
  The StreamableHTTP transport
  StreamableHTTP in depth
  State and the StreamableHTTP transport

Assessment and next steps
  Assessment on MCP concepts (Quiz)
  Completion badge