Sampling lets an MCP (Model Context Protocol) server use a language model like Claude through a connected MCP client. Instead of calling Claude directly, the server asks the client to make the call on its behalf. This shifts the responsibility and cost of text generation from the server to the client.

The Problem Sampling Solves

Imagine you have an MCP server with a research tool that fetches information from Wikipedia. After gathering all that data, you need to summarize it into a coherent report. You have two options:

[Figure: Sequence diagram of Option 1. The MCP server is given direct access to Claude, so after the research tool fetches Wikipedia results, the server itself asks Claude to summarize them.]

Option 1: Give the MCP server direct access to Claude. The server would need its own API key, handle authentication, manage costs, and implement all the Claude integration code. This works but adds significant complexity.

[Figure: Sequence diagram of Option 2. The MCP server generates a prompt and asks the MCP client "Could you call Claude for me?" The client calls Claude on the server's behalf and returns the results of the call.]

Option 2: Use sampling. The server generates a prompt and asks the client "Could you call Claude for me?" The client, which already has a connection to Claude, makes the call and returns the results.

How Sampling Works

The flow is straightforward:

  • Server gathers the material it needs (like fetching Wikipedia articles)
  • Server creates a prompt asking for text generation
  • Server sends a sampling request to the client
  • Client calls Claude with the provided prompt
  • Client returns the generated text to the server
  • Server uses the generated text in its response
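
The steps above can be sketched in a single process, without the MCP SDK or a real model. Everything here is a hypothetical stand-in (fake_model, Client, Server, research), so treat it as an illustration of who calls whom rather than of the real API.

```python
import asyncio
from typing import Awaitable, Callable


async def fake_model(prompt: str) -> str:
    # Hypothetical stand-in for Claude: reports a word count instead of real text.
    return f"Summary of {len(prompt.split())} words"


class Client:
    """Hypothetical client: the only side that talks to the model."""

    async def handle_sampling_request(self, prompt: str) -> str:
        # The client calls the model and hands the generated text back.
        return await fake_model(prompt)


class Server:
    """Hypothetical server: holds a way to ask the client, not a model connection."""

    def __init__(self, request_sampling: Callable[[str], Awaitable[str]]):
        self.request_sampling = request_sampling

    async def research(self, topic: str) -> str:
        # Placeholder for fetching Wikipedia articles.
        articles = [f"Article about {topic}"]
        # Build the prompt from the gathered material.
        prompt = "Summarize: " + " ".join(articles)
        # Send the sampling request and wait for the client's reply.
        summary = await self.request_sampling(prompt)
        # Use the generated text in the tool's response.
        return f"Report on {topic}: {summary}"


if __name__ == "__main__":
    server = Server(Client().handle_sampling_request)
    print(asyncio.run(server.research("MCP")))  # Report on MCP: Summary of 4 words
```

Notice that Server never references fake_model. It only knows how to send a prompt and wait for text to come back.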

Benefits of Sampling

  • Reduces server complexity: The server doesn't need to integrate with language models directly
  • Shifts cost burden: The client pays for token usage, not the server
  • No server-side API key: The server doesn't need credentials for Claude
  • Well suited to public servers: The server's operator isn't billed for every user's model calls

Implementation

Setting up sampling requires code on both sides:

Server Side

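In your tool function, call the session's create_message method to request text generation (the server name "summarizer" is a hypothetical placeholder):

python
from mcp.server.fastmcp import Context, FastMCP
from mcp.types import SamplingMessage, TextContent

mcp = FastMCP("summarizer")  # hypothetical server name


@mcp.tool()
async def summarize(text_to_summarize: str, ctx: Context) -> str:
    prompt = f"Please summarize the following text:\n{text_to_summarize}"

    # Ask the connected client to run this prompt through its model
    result = await ctx.session.create_message(
        messages=[
            SamplingMessage(
                role="user",
                content=TextContent(
                    type="text",
                    text=prompt,
                ),
            )
        ],
        max_tokens=4000,
        system_prompt="You are a helpful research assistant",
    )

    # This tool can only use a text reply
    if result.content.type == "text":
        return result.content.text
    else:
        raise ValueError("Sampling failed")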
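
It can help to see roughly what create_message sends to the client. This sketch builds the JSON-RPC request by hand and reads the reply, using the method and field names from the MCP specification (sampling/createMessage, systemPrompt, maxTokens). The two helper functions are hypothetical, optional fields are left out, and in practice the SDK does this work for you.

```python
import json


def build_sampling_request(
    request_id: int, prompt: str, system_prompt: str, max_tokens: int
) -> dict:
    # Hypothetical helper: a minimal sampling request with one user message.
    return {
        "jsonrpc": "2.0",
        "id": request_id,
        "method": "sampling/createMessage",
        "params": {
            "messages": [
                {"role": "user", "content": {"type": "text", "text": prompt}}
            ],
            "systemPrompt": system_prompt,
            "maxTokens": max_tokens,
        },
    }


def extract_text(response: dict) -> str:
    # Hypothetical helper: assumes the result holds a single content block.
    if "error" in response:
        raise ValueError(response["error"]["message"])
    content = response["result"]["content"]
    if content["type"] != "text":
        raise ValueError("Sampling failed")
    return content["text"]


if __name__ == "__main__":
    request = build_sampling_request(
        1, "Please summarize this.", "You are a helpful research assistant", 4000
    )
    print(json.dumps(request, indent=2))
```

The type check matters because a sampling result can carry non-text content, such as an image, which a summarizing tool can't return as a string.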

Client Side

Create a sampling callback that handles the server's requests:

python
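from mcp.shared.context import RequestContext
from mcp.types import CreateMessageRequestParams, CreateMessageResult, TextContent


async def sampling_callback(
    context: RequestContext, params: CreateMessageRequestParams
) -> CreateMessageResult:
    # Call Claude using the Anthropic SDK (chat is a helper defined in your client)
    text = await chat(params.messages)

    return CreateMessageResult(
        role="assistant",
        model=model,  # the model name your client is configured to use
        content=TextContent(type="text", text=text),
    )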
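
The callback relies on a chat helper that isn't shown. Here is one minimal way it might look, assuming each sampling message holds a single text block and that client is an AsyncAnthropic instance from the Anthropic SDK. The names make_chat and to_anthropic_messages are hypothetical.

```python
from typing import Optional


def to_anthropic_messages(sampling_messages) -> list:
    # Hypothetical helper: converts MCP sampling messages to role/content dicts.
    # Assumption: each message carries a single content block.
    converted = []
    for message in sampling_messages:
        if message.content.type != "text":
            raise ValueError("This sketch only handles text content")
        converted.append({"role": message.role, "content": message.content.text})
    return converted


def make_chat(client, model: str):
    # Hypothetical factory: client is assumed to be an AsyncAnthropic instance.
    async def chat(
        messages, max_tokens: int = 4000, system: Optional[str] = None
    ) -> str:
        request = {
            "model": model,
            "max_tokens": max_tokens,
            "messages": to_anthropic_messages(messages),
        }
        # Only send a system prompt when one was provided.
        if system:
            request["system"] = system
        response = await client.messages.create(**request)
        # Join the text blocks of the reply into one string.
        return "".join(block.text for block in response.content if block.type == "text")

    return chat
```

You would build the helper once with chat = make_chat(AsyncAnthropic(), model). Calling chat(params.messages) drops the server's token limit and system prompt, so to honor them you could call chat(params.messages, params.maxTokens, params.systemPrompt), assuming your SDK version exposes those field names.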

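Then pass this callback when creating your client session. Here read and write are the streams opened by your transport, and run is a hypothetical wrapper, since async with has to sit inside an async function:

python
from mcp import ClientSession


async def run(read, write):  # hypothetical wrapper; streams come from the transport
    async with ClientSession(
        read,
        write,
        sampling_callback=sampling_callback,
    ) as session:
        await session.initialize()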
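
Once the session is initialized, calling the summarize tool is what triggers sampling. A small sketch of that call, assuming session is an initialized ClientSession whose call_tool result exposes content and isError; request_summary is a hypothetical name.

```python
async def request_summary(session, text: str) -> str:
    # Hypothetical helper: session is assumed to be an initialized ClientSession.
    # While this call is pending, the server sends its sampling request and the
    # session answers it through the registered sampling callback.
    result = await session.call_tool(
        "summarize", arguments={"text_to_summarize": text}
    )
    output = "".join(block.text for block in result.content if block.type == "text")
    # Assumption: tool failures are reported through the isError flag.
    if result.isError:
        raise RuntimeError(output)
    return output
```

You would await request_summary(session, text) inside the async with block. The client code never invokes sampling_callback directly; the session does that when the server's request arrives.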

When to Use Sampling

Sampling is most valuable when you are building publicly accessible MCP servers, where you don't want unknown users generating unlimited text at your expense. With sampling, each client pays for its own model usage while still benefiting from your server's functionality.
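
A rough way to picture the difference, assuming simple per-token pricing and counting model charges only (not hosting). All symbols are introduced here for illustration: N requests, input and output token counts t for each request, and per-token prices p.

```latex
C_{\text{server}}^{\text{direct}} = \sum_{i=1}^{N} \left( p_{\text{in}}\, t_{\text{in},i} + p_{\text{out}}\, t_{\text{out},i} \right),
\qquad
C_{\text{server}}^{\text{sampling}} = 0
```

With direct access, the server's bill grows with every request. With sampling, each term of the sum is paid by the client that made request i.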

In short, sampling moves the model integration from your server to the client, which often already has the necessary connection and credentials in place.