Claude Academy
Lesson 2 of 11 · Model Context Protocol: Advanced Topics
Sampling walkthrough
Lesson 2 · 15 min

Core MCP features
  Sampling
  Sampling walkthrough
  Log and progress notifications
  Notifications walkthrough
  Roots
  Roots walkthrough

Transports and communication
  JSON message types
  The STDIO transport
  The StreamableHTTP transport
  StreamableHTTP in depth
  State and the StreamableHTTP transport

Assessment and next steps
  Assessment on MCP concepts · Quiz
  Completion badge