The stateless_http and json_response flags control whether an MCP server tracks client sessions and whether it streams its responses. Both choices determine which MCP features keep working, so understand them before you scale your server or deploy it to production.

When You Need Stateless HTTP

Imagine you build an MCP server that becomes popular. Initially, you might have just a few clients connecting to a single server instance:

[Figure: Three MCP clients, one labeled "You" and two labeled "Someone else", all connecting to one MCP server on a remote machine.]

As your server grows, you might have thousands of clients trying to connect. Running a single server instance won't scale to handle all that traffic:

[Figure: Three MCP clients, yours and two others, plus 99999 other people, all connecting to one MCP server on a remote machine.]

The typical solution is horizontal scaling - running multiple server instances behind a load balancer:

[Figure: Three MCP clients, yours and two others, all routed through one load balancer that distributes to three MCP servers.]

But here's where things get complicated. Remember that an MCP client talks to an HTTP server over two separate kinds of connection:

  • A long-lived GET SSE (server-sent events) connection for receiving server-to-client requests
  • POST requests for calling tools and receiving their responses

[Figure: A "GET SSE Response" arrow from one of two MCP servers up to the MCP client, with the load balancer between them.]
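To make the two connection types concrete, here is a minimal sketch that builds (but does not send) one request of each kind. The endpoint URL, session ID, and add tool are hypothetical placeholders, and other headers a real client may send are left out.

```python
import json
from urllib.request import Request

# Hypothetical values: use your own endpoint and the ID your server issued.
ENDPOINT = "http://localhost:8000/mcp"
SESSION_ID = "example-session-id"

# Long-lived GET: the server pushes its own requests down this SSE stream.
listen = Request(
    ENDPOINT,
    method="GET",
    headers={"Accept": "text/event-stream", "Mcp-Session-Id": SESSION_ID},
)

# JSON-RPC message calling a hypothetical "add" tool.
call_body = {
    "jsonrpc": "2.0",
    "id": 1,
    "method": "tools/call",
    "params": {"name": "add", "arguments": {"a": 1, "b": 2}},
}

# Short-lived POST: the client accepts either plain JSON or an SSE stream back.
call_tool = Request(
    ENDPOINT,
    data=json.dumps(call_body).encode("utf-8"),
    method="POST",
    headers={
        "Content-Type": "application/json",
        "Accept": "application/json, text/event-stream",
        "Mcp-Session-Id": SESSION_ID,
    },
)
```

The session ID header is what ties the two requests together. To a load balancer that doesn't route on that header, they look like unrelated HTTP requests.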

With a load balancer, these requests might get routed to different server instances. If your tool needs to use Claude (through sampling), the instance handling the POST request has to send a request back to the client, but the GET SSE connection may be held open by another instance. The two instances would then need to share session state and relay messages to each other, which is a complex coordination problem.

[Figure: One MCP client and two servers, showing a GET SSE Response from one server and a POST SSE Response with a Create Message Request and a Call Tool Result.]
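A toy simulation can show the failure. This sketch assumes a round-robin load balancer, instances that keep open streams only in their own memory, and sampling requests that travel over the GET SSE stream. The Instance class and its methods are hypothetical and not part of any MCP library.

```python
from itertools import cycle


class Instance:
    """Hypothetical server instance that keeps SSE streams in local memory."""

    def __init__(self, name: str) -> None:
        self.name = name
        self.streams: dict[str, list[str]] = {}  # session ID -> queued messages

    def handle_get(self, session_id: str) -> str:
        # Opening the GET SSE stream registers it on this instance only.
        self.streams[session_id] = []
        return f"{self.name}: stream open"

    def handle_sampling_tool(self, session_id: str) -> str:
        # Assumption: the sampling request must go out over the GET stream.
        stream = self.streams.get(session_id)
        if stream is None:
            return f"{self.name}: no stream for {session_id}"
        stream.append("sampling/createMessage")
        return f"{self.name}: sampling request sent"


# Assumption: round-robin routing, so consecutive requests alternate instances.
balancer = cycle([Instance("A"), Instance("B")])

get_result = next(balancer).handle_get("s1")
post_result = next(balancer).handle_sampling_tool("s1")
print(get_result)   # A: stream open
print(post_result)  # B: no stream for s1
```

Instance B receives the tool call, but only instance A can reach the client.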

How Stateless HTTP Solves This

Setting stateless_http=True eliminates this coordination problem: the server handles each request independently, so any instance can serve it. That comes with significant trade-offs:

[Figure: FastMCP constructor with the stateless_http=True and json_response=True arguments, each tied to the trade-offs listed below.]
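As a rough guide, the configuration might look like the sketch below, assuming a 1.x release of the official MCP Python SDK (the import path and options may differ in other versions). The server name and the add tool are hypothetical.

```python
# Assumption: MCP Python SDK 1.x, installed with `pip install mcp`.
from mcp.server.fastmcp import FastMCP

mcp = FastMCP(
    "example-server",     # hypothetical server name
    stateless_http=True,  # no sessions, so any instance can serve any request
    json_response=True,   # plain JSON replies to POST requests instead of SSE
)


@mcp.tool()
def add(a: int, b: int) -> int:
    """Hypothetical tool that needs neither sampling nor progress updates."""
    return a + b


# ASGI application for the streamable HTTP transport.
app = mcp.streamable_http_app()
```

If the file is named server.py (an assumption), each instance behind the load balancer could be started with uvicorn server:app.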

When stateless HTTP is enabled:

  • No session IDs - the server can't track individual clients across requests
  • No server-to-client requests - the GET SSE pathway becomes unavailable
  • No sampling - the server can't ask the client to run Claude or another AI model on its behalf
  • No progress reports - the server can't send progress updates during long operations
  • No subscriptions - the server can't notify clients about resource updates

Besides easier scaling, there's one more benefit: client initialization is no longer required. Clients can make requests directly without the initial handshake.

[Figure: A solid POST SSE Response arrow from the MCP client to the server and a dashed grey GET SSE Response arrow back.]
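The effect of skipping the handshake can be sketched by listing the JSON-RPC messages a client sends before its first tool result. The build_messages helper, the client name and version, the chosen protocol version, and the add tool are illustrative assumptions.

```python
def build_messages(stateless: bool) -> list[dict]:
    """Hypothetical helper: messages a client POSTs to make one tool call."""
    call = {
        "jsonrpc": "2.0",
        "id": 2,
        "method": "tools/call",
        "params": {"name": "add", "arguments": {"a": 1, "b": 2}},  # hypothetical tool
    }
    if stateless:
        # No session to establish, so the tool call can go out first.
        return [call]

    initialize = {
        "jsonrpc": "2.0",
        "id": 1,
        "method": "initialize",
        "params": {
            "protocolVersion": "2025-03-26",  # assumption: use the version you target
            "capabilities": {},
            "clientInfo": {"name": "example-client", "version": "0.1.0"},
        },
    }
    # Notifications carry no id because they expect no response.
    initialized = {"jsonrpc": "2.0", "method": "notifications/initialized"}
    return [initialize, initialized, call]


print([m["method"] for m in build_messages(stateless=False)])
# ['initialize', 'notifications/initialized', 'tools/call']
print([m["method"] for m in build_messages(stateless=True)])
# ['tools/call']
```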

Understanding JSON Response

The json_response=True flag is simpler: it disables streaming for POST responses. Instead of a series of SSE messages while a tool executes, the client receives only the final result as plain JSON.

With streaming disabled:

  • No intermediate progress messages
  • No log messages sent to the client during execution
  • Just the final tool result
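To see the difference from the client's side, here is a minimal sketch that parses both response shapes. The parse_response helper and the sample messages are hypothetical, and the SSE parsing covers only data lines rather than the full event stream format.

```python
import json


def parse_response(content_type: str, body: str) -> list[dict]:
    """Hypothetical helper: return every JSON-RPC message in a POST response."""
    if content_type.startswith("application/json"):
        return [json.loads(body)]  # one message: the final result

    messages = []
    # SSE events are separated by a blank line; normalize CRLF first.
    for event in body.replace("\r\n", "\n").strip().split("\n\n"):
        data = "\n".join(
            line[len("data:"):].lstrip()
            for line in event.splitlines()
            if line.startswith("data:")
        )
        if data:
            messages.append(json.loads(data))
    return messages


# Hypothetical sample messages: one log notification and one tool result.
log = {
    "jsonrpc": "2.0",
    "method": "notifications/message",
    "params": {"level": "info", "data": "Adding numbers"},
}
result = {
    "jsonrpc": "2.0",
    "id": 1,
    "result": {"content": [{"type": "text", "text": "3"}]},
}

sse_body = "".join(
    f"event: message\ndata: {json.dumps(m)}\n\n" for m in (log, result)
)
streamed = parse_response("text/event-stream", sse_body)
plain = parse_response("application/json", json.dumps(result))
print(len(streamed), len(plain))  # 2 1
```

Both responses end with the same result. Only the streamed one carries the log message that came before it.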

When to Use These Flags

Use stateless HTTP when:

  • You need horizontal scaling with load balancers
  • You don't need server-initiated requests or notifications
  • Your tools don't require AI model sampling
  • You want to minimize connection overhead

Use JSON response when:

  • You don't need streaming responses
  • You prefer simpler, non-streaming HTTP responses
  • You're integrating with systems that expect plain JSON
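These guidelines can be condensed into a small decision helper. It is one possible reading of the two lists, not an official rule, and the function and its parameter names are hypothetical.

```python
def choose_flags(
    *, load_balanced: bool, needs_server_requests: bool, needs_streaming: bool
) -> dict[str, bool]:
    """Hypothetical helper mapping requirements to the two server flags."""
    if load_balanced and needs_server_requests:
        # Stateless mode removes sampling and subscriptions, so the flags
        # alone cannot satisfy both requirements.
        raise ValueError("stateless mode cannot send server-to-client requests")
    return {
        "stateless_http": load_balanced,
        "json_response": not needs_streaming,
    }


flags = choose_flags(
    load_balanced=True, needs_server_requests=False, needs_streaming=False
)
print(flags)  # {'stateless_http': True, 'json_response': True}
```

The error case marks the real design decision: a server that needs both load balancing and sampling has to stay stateful and solve the coordination problem another way, for example by routing each session to the same instance.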

Development vs Production

If you develop locally with the standard I/O (stdio) transport but plan to deploy over HTTP, test with the same transport and flags you'll use in production. A tool that relies on sampling or progress updates can work over stdio and then fail on a stateless HTTP server, and it's better to catch that during development than after deployment.
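One way to keep the two environments aligned is to read the transport and flags from environment variables and default to HTTP. In this sketch the variable names, helper functions, and server name are hypothetical, and the FastMCP calls assume a 1.x release of the official MCP Python SDK.

```python
import os
from collections.abc import Mapping


def load_settings(env: Mapping[str, str]) -> dict:
    """Read hypothetical MCP_* variables, defaulting to the HTTP transport."""

    def flag(name: str) -> bool:
        return env.get(name, "false").lower() == "true"

    return {
        "transport": env.get("MCP_TRANSPORT", "streamable-http"),
        "stateless_http": flag("MCP_STATELESS_HTTP"),
        "json_response": flag("MCP_JSON_RESPONSE"),
    }


def serve() -> None:
    """Start the server with the settings found in the process environment."""
    # Imported here so load_settings can be tested without the SDK installed.
    # Assumption: MCP Python SDK 1.x.
    from mcp.server.fastmcp import FastMCP

    settings = load_settings(os.environ)
    mcp = FastMCP(
        "example-server",  # hypothetical name; register tools on this object
        stateless_http=settings["stateless_http"],
        json_response=settings["json_response"],
    )
    mcp.run(transport=settings["transport"])


print(load_settings({"MCP_STATELESS_HTTP": "true"}))
# {'transport': 'streamable-http', 'stateless_http': True, 'json_response': False}
```

Calling serve() from your entry point, with the same variables set locally and in production, means both run the same transport and flags.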

Each flag trades features for simpler operation, so choose them by weighing your scaling needs against the MCP features your tools depend on.