StreamableHTTP is MCP's solution to a fundamental problem: some MCP functionality requires the server to make requests to the client, but HTTP makes this challenging. Let's explore how StreamableHTTP works around this limitation and when you might need to break that workaround.

The Core Problem

Some MCP features, such as sampling, notifications, and logging, rely on the server sending messages that the client did not directly ask for. HTTP, however, is designed for clients to make requests to servers, not the other way around: a server can only send data as a response to a request the client has already opened. StreamableHTTP works around this using Server-Sent Events (SSE).

How StreamableHTTP Works

The workaround is a multi-step process: the client first sets up a session, then opens long-lived HTTP responses that the server can write to.

[Figure: The three initialization messages listed below. The Initialized Notification carries the session ID and gets no result back.]

Initial Connection Setup

The process starts like any MCP connection:

  • Client sends an Initialize Request to the server
  • Server responds with an Initialize Result that includes a special mcp-session-id header
  • Client sends an Initialized Notification with the session ID

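This session ID is crucial: it uniquely identifies the client's session, and the client must include it in the mcp-session-id header of every later request so the server can tie those separate HTTP requests together.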
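Here is a minimal sketch of the three-step handshake, using an in-memory object in place of a real HTTP endpoint. ToyServer and handshake are hypothetical names, and the message params and results are left empty for brevity, so treat this as an illustration of how the session ID travels rather than a working MCP client.

```python
import uuid


class ToyServer:
    """Hypothetical in-memory stand-in for an MCP endpoint (not an SDK class)."""

    def __init__(self):
        self.sessions = set()

    def post(self, headers, message):
        """Handle one POST and return (status, response headers, body)."""
        if message["method"] == "initialize":
            # Issue a new session ID in a response header.
            session_id = uuid.uuid4().hex
            self.sessions.add(session_id)
            # Assumption: the result is emptied out; a real one lists capabilities.
            body = {"jsonrpc": "2.0", "id": message["id"], "result": {}}
            return 200, {"mcp-session-id": session_id}, body

        session_id = headers.get("mcp-session-id")
        if session_id is None:
            return 400, {}, None  # Header missing after initialization.
        if session_id not in self.sessions:
            return 404, {}, None  # Session unknown to this server.
        if "id" not in message:
            return 202, {}, None  # Notifications are accepted with no result.
        return 200, {}, {"jsonrpc": "2.0", "id": message["id"], "result": {}}


def handshake(server):
    """Hypothetical helper: run the three steps and return the session headers."""
    # Steps 1 and 2: send the Initialize Request, read the ID from the result.
    request = {"jsonrpc": "2.0", "id": 1, "method": "initialize", "params": {}}
    _, response_headers, _ = server.post({}, request)
    headers = {"mcp-session-id": response_headers["mcp-session-id"]}

    # Step 3: send the Initialized Notification (no "id", so no result).
    notification = {"jsonrpc": "2.0", "method": "notifications/initialized"}
    status, _, _ = server.post(headers, notification)
    if status != 202:
        raise RuntimeError(f"initialization failed with status {status}")
    return headers


server = ToyServer()
session_headers = handshake(server)
ping = {"jsonrpc": "2.0", "id": 2, "method": "ping"}
print(server.post(session_headers, ping)[0])  # 200
print(server.post({}, ping)[0])  # 400
```

The same request succeeds or fails depending only on whether the session header is present.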

The SSE Workaround

After initialization, the client can make a GET request to establish a Server-Sent Events connection. This creates a long-lived HTTP response that the server can use to stream messages back to the client at any time.

[Figure: A GET to mcp-server.com/mcp/ with an mcp-session-id header, answered by an SSE response that can be held open arbitrarily long.]

This SSE connection is the key to allowing server-to-client communication. The server can now send requests, notifications, and other messages through this persistent channel.
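To make this concrete, here is a minimal sketch of the client side: building the GET request and reading JSON-RPC messages out of an SSE byte stream. The helper names, the https:// scheme, the session ID value, and the canned stream are assumptions for illustration, and the parser handles only data lines, ignoring event names, event IDs, and reconnection.

```python
import io
import json
import urllib.request


def build_stream_request(url, session_id):
    """Hypothetical helper: the GET that asks the server for an SSE stream."""
    headers = {"Accept": "text/event-stream", "mcp-session-id": session_id}
    return urllib.request.Request(url, headers=headers, method="GET")


def read_sse_messages(stream):
    """Hypothetical helper: yield one JSON message per SSE event."""
    data_lines = []
    for raw_line in stream:
        line = raw_line.decode("utf-8").rstrip("\r\n")
        if line.startswith("data:"):
            data_lines.append(line[len("data:"):])
        elif line == "":
            # A blank line ends the event; skip events with no payload.
            payload = "\n".join(data_lines).strip()
            data_lines = []
            if payload:
                yield json.loads(payload)


# Assumption: the scheme and session ID below are placeholders.
request = build_stream_request("https://mcp-server.com/mcp/", "example-session")

# Canned bytes stand in for the open HTTP response: one server-initiated request.
canned = io.BytesIO(
    b"event: message\n"
    b'data: {"jsonrpc": "2.0", "id": 1, "method": "sampling/createMessage"}\n'
    b"\n"
)
for message in read_sse_messages(canned):
    print(message["method"])  # sampling/createMessage
```

Against a live server, you would pass the response from urllib.request.urlopen(request) in place of the canned bytes. The stream is one-way, so the client answers a server-initiated request with a separate POST.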

Tool Calls and Dual SSE Connections

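When the client makes a tool call, things get more complex. The server answers the tool call's POST with its own SSE stream, alongside the one the client opened earlier with GET.

[Figure: Between two SSE responses from the MCP server, the client sends a Call Tool Request POST with an mcp-session-id header.]

Two separate SSE connections are now open: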

  • Primary SSE Connection: Used for server-initiated requests and stays open indefinitely
  • Tool-Specific SSE Connection: Created for each tool call and closes automatically when the tool result is sent
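The short life of the tool-specific connection can be sketched with a generator standing in for the SSE response to the POST. The function names and message contents are hypothetical; the point is that the client reads until it sees the response to its own request, after which the stream ends.

```python
def fake_tool_stream(request_id):
    """Hypothetical stand-in for the SSE response to one Call Tool Request."""
    yield {
        "jsonrpc": "2.0",
        "method": "notifications/message",
        "params": {"level": "info", "data": "working"},
    }
    yield {
        "jsonrpc": "2.0",
        "id": request_id,
        "result": {"content": [{"type": "text", "text": "done"}]},
    }
    # The generator ends here, like the server closing the connection.


def read_tool_result(stream, request_id):
    """Hypothetical helper: return (response, messages received before it)."""
    earlier = []
    for message in stream:
        # A response has no "method" and echoes the ID of the request.
        if "method" not in message and message.get("id") == request_id:
            return message, earlier
        earlier.append(message)
    raise ConnectionError("stream closed before the tool result arrived")


stream = fake_tool_stream(request_id=2)
response, earlier = read_tool_result(stream, request_id=2)
print(response["result"]["content"][0]["text"])  # done
print(len(earlier))  # 1
print(next(stream, "closed"))  # closed
```

Checking for a missing "method" field matters because client and server number their requests independently, so an ID match alone does not prove a message is the response.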

Message Routing

In the setup described here, the server picks a connection based on the type of message:

  • Progress notifications: Sent through the primary SSE connection
  • Logging messages and tool results: Sent through the tool-specific SSE connection

[Figure: The Call Tool Request is POSTed to mcp-server.com/mcp/ with the mcp-session-id header. SSE responses can stay open arbitrarily long.]
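The routing rules above can be written as a small function. This is a minimal sketch with a hypothetical name, choose_stream, and it assumes that anything other than a log message or a tool result goes to the primary connection; it mirrors this lesson's description, not any SDK's internal code.

```python
def choose_stream(message):
    """Hypothetical router: pick a connection for a message sent during a tool call."""
    method = message.get("method")
    if method is None:
        return "tool"  # No method means this is the response (the tool result).
    if method == "notifications/message":
        return "tool"  # Logging message.
    # Assumption: progress and server-initiated requests use the primary stream.
    return "primary"


outgoing = [
    {"jsonrpc": "2.0", "method": "notifications/progress", "params": {}},
    {"jsonrpc": "2.0", "method": "notifications/message", "params": {}},
    {"jsonrpc": "2.0", "id": 2, "result": {}},
]
print([choose_stream(m) for m in outgoing])  # ['primary', 'tool', 'tool']
```

Other servers may split messages differently, since the MCP specification also allows notifications related to a request on that request's own stream. A client is safer handling notifications on whichever connection they arrive.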

Configuration Flags That Break the Workaround

StreamableHTTP includes two important configuration options:

  • stateless_http
  • json_response

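Setting either of these to True breaks part of the SSE workaround. With stateless_http, the server stops issuing and tracking session IDs, so it cannot tie separate HTTP requests to the same client. With json_response, a POST is answered with a single JSON body instead of an SSE stream, so messages cannot be streamed ahead of the result. You might want these flags in certain scenarios, but enabling them limits the MCP functionality that depends on server-to-client communication.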
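Here is a minimal sketch of what each flag takes away, as seen on the wire. The two functions are hypothetical models rather than SDK code, and they assume that in JSON mode any messages produced before the result are simply dropped from the response.

```python
import json
import uuid


def initialize_headers(stateless_http):
    """Hypothetical model: extra headers on the Initialize Result."""
    if stateless_http:
        return {}  # No session ID is issued.
    return {"mcp-session-id": uuid.uuid4().hex}


def tool_call_response(messages, json_response):
    """Hypothetical model: return (content type, body) for a tool call POST.

    Assumption: the last item in messages is the tool result.
    """
    if json_response:
        # One JSON body: only the final result is delivered.
        return "application/json", json.dumps(messages[-1])
    # SSE: every message is delivered as its own event, in order.
    events = "".join(f"data: {json.dumps(m)}\n\n" for m in messages)
    return "text/event-stream", events


messages = [
    {"jsonrpc": "2.0", "method": "notifications/message", "params": {}},
    {"jsonrpc": "2.0", "id": 2, "result": {}},
]
for flag in (False, True):
    content_type, body = tool_call_response(messages, json_response=flag)
    print(content_type, "notifications/message" in body)
# text/event-stream True
# application/json False
print(initialize_headers(stateless_http=True))  # {}
```

In this model the tool result arrives either way; what disappears is the log message in JSON mode and the session ID in stateless mode.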

Key Takeaways

StreamableHTTP is more complex than other MCP transports because it has to work around HTTP's limitations. The SSE-based workaround enables full MCP functionality over HTTP, but understanding the dual-connection model is crucial for debugging and optimization.

When building MCP applications with StreamableHTTP, remember two things: once the server issues a session ID, the client must send it with every request after initialization, and the transport automatically manages multiple SSE connections to carry the different types of server-to-client communication.