MCP clients and servers communicate by exchanging JSON messages, but how do these messages actually get transmitted? The communication channel is called a transport, and there are several ways to implement one: HTTP requests, WebSockets, or even JSON written on a postcard (though that last one isn't recommended for production use).
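
One way to picture a transport is as anything that can send and receive a JSON message. Here is a minimal sketch of that idea, assuming an in-memory channel built from two queues. The names Transport, InMemoryTransport, and connected_pair are hypothetical.

```python
import json
from queue import Queue
from typing import Any, Protocol


class Transport(Protocol):
    """Hypothetical interface: anything that can carry JSON messages."""

    def send(self, message: dict[str, Any]) -> None: ...

    def receive(self) -> dict[str, Any]: ...


class InMemoryTransport:
    """Hypothetical transport that moves serialized JSON through queues."""

    def __init__(self, inbox: Queue, outbox: Queue) -> None:
        self._inbox = inbox
        self._outbox = outbox

    def send(self, message: dict[str, Any]) -> None:
        # Serialize to text, as a real channel would have to.
        self._outbox.put(json.dumps(message))

    def receive(self) -> dict[str, Any]:
        # Block until the other side has sent something, then parse it.
        return json.loads(self._inbox.get())


def connected_pair() -> tuple[Transport, Transport]:
    """Hypothetical helper: one side's outbox is the other side's inbox."""
    to_client, to_server = Queue(), Queue()
    return (
        InMemoryTransport(inbox=to_client, outbox=to_server),
        InMemoryTransport(inbox=to_server, outbox=to_client),
    )


client, server = connected_pair()
client.send({"jsonrpc": "2.0", "id": 1, "method": "ping"})
received = server.receive()
print(received["method"])  # prints "ping"
```

Code written against send and receive doesn't need to know how the bytes travel, which is what lets the same messages ride on different transports.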

The Stdio Transport

When you're first developing an MCP server or client, you'll most likely use the stdio transport. The approach is straightforward: the client launches the MCP server as a subprocess and communicates with it through the server's standard input and output streams.

Diagram of the stdio transport: an MCP client sends messages to an MCP server through the server's stdin, and the server sends messages back through stdout; either side can send a message at any time, and it only works when both run on the same machine

Here's how it works:

  • The client sends messages by writing to the server's stdin
  • The server sends messages back by writing to its stdout
  • Either the server or the client can send a message at any time
  • The client and server must run on the same machine, because the server is a subprocess of the client
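
The steps above can be sketched with nothing but the standard library. This is a minimal sketch, assuming one JSON message per line and a hypothetical stand-in server (SERVER_CODE) that answers every request with an empty result. It is not a real MCP server.

```python
import json
import subprocess
import sys

# Hypothetical stand-in server: replies to each request with an empty result.
SERVER_CODE = """
import json, sys
for line in sys.stdin:
    request = json.loads(line)
    reply = {"jsonrpc": "2.0", "id": request["id"], "result": {}}
    print(json.dumps(reply), flush=True)
"""

# The client launches the server as a subprocess and holds both pipes.
with subprocess.Popen(
    [sys.executable, "-c", SERVER_CODE],
    stdin=subprocess.PIPE,
    stdout=subprocess.PIPE,
    encoding="utf-8",
) as server:
    # Client to server: write one line to the server's stdin.
    request = {"jsonrpc": "2.0", "id": 1, "method": "ping"}
    server.stdin.write(json.dumps(request) + "\n")
    server.stdin.flush()

    # Server to client: read one line from the server's stdout.
    reply = json.loads(server.stdout.readline())

    # Closing stdin ends the server's read loop, so the process exits.
    server.stdin.close()
    server.wait()

print(reply)
```

Both sides flush after writing; otherwise a message can sit in a buffer while the other side waits for it. Because stdout carries the protocol, a server should send its debug output to stderr instead.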

Seeing Stdio in Action

You can test an MCP server directly from your terminal without writing a separate client. When you run a stdio server with uv run server.py, it reads from stdin and writes responses to stdout. This means you can paste JSON messages into your terminal, one message per line, and see the server's responses immediately.

The terminal then shows the complete message exchange, including the initialization messages and tool calls you paste in alongside the server's replies.
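
To have something to paste, you can generate the messages as single lines of JSON. This is a sketch: the client name terminal-test and the tool add (with arguments a and b) are hypothetical placeholders for your own values.

```python
import json

messages = [
    {
        "jsonrpc": "2.0",
        "id": 1,
        "method": "initialize",
        "params": {
            "protocolVersion": "2025-11-25",
            "capabilities": {},
            # Hypothetical client name and version.
            "clientInfo": {"name": "terminal-test", "version": "0.1.0"},
        },
    },
    # A notification, so it has no id.
    {"jsonrpc": "2.0", "method": "notifications/initialized"},
    {
        "jsonrpc": "2.0",
        "id": 2,
        "method": "tools/call",
        # Hypothetical tool: replace with one your server defines.
        "params": {"name": "add", "arguments": {"a": 1, "b": 2}},
    },
]

# Without an indent argument, json.dumps keeps each message on one line.
lines = [json.dumps(message, separators=(",", ":")) for message in messages]
for line in lines:
    print(line)
```

Paste the printed lines into the running server one at a time, waiting for the reply to the first line before sending the second. Pretty-printed JSON won't work, since the server treats each line as a complete message.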

MCP Connection Sequence

Every MCP connection must start with a specific three-message handshake:

Sequence diagram of the MCP handshake: the client sends an Initialize Request to the server, the server replies with an Initialize Result, then the client sends an Initialized Notification for which no result comes back

  1. Initialize Request - Client sends this first
  2. Initialize Result - Server responds with capabilities
  3. Initialized Notification - Client confirms (no response expected)

Only after this handshake can you send other requests like tool calls or prompt listings.
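
From the server's side, the handshake acts as a gate that opens after the third message. Here is a simplified sketch, assuming the client's protocol version is always acceptable. The class HandshakeServer, the server name demo, and the choice of error code for early requests are illustrative assumptions rather than SDK behavior.

```python
from typing import Any, Optional

Message = dict[str, Any]


class HandshakeServer:
    """Hypothetical server that rejects requests until the handshake completes."""

    def __init__(self) -> None:
        self.answered_initialize = False
        self.ready = False

    def handle(self, message: Message) -> Optional[Message]:
        method = message["method"]
        if method == "initialize":
            # Steps 1 and 2: answer the Initialize Request with capabilities.
            self.answered_initialize = True
            return self._reply(message, result={
                # Assumption: accept whatever version the client proposed.
                "protocolVersion": message["params"]["protocolVersion"],
                "capabilities": {"tools": {}},
                "serverInfo": {"name": "demo", "version": "0.1.0"},  # hypothetical
            })
        if method == "notifications/initialized":
            # Step 3: open the gate, and send nothing back.
            self.ready = self.answered_initialize
            return None
        if "id" not in message:
            return None  # Other notifications get no reply either.
        if not self.ready:
            # Assumption: reuse JSON-RPC's "Invalid Request" code here.
            return self._reply(message, error={"code": -32600, "message": "Not initialized"})
        if method == "tools/list":
            return self._reply(message, result={"tools": []})
        return self._reply(message, error={"code": -32601, "message": "Method not found"})

    @staticmethod
    def _reply(request: Message, **body: Any) -> Message:
        # A response echoes the id of the request it answers.
        return {"jsonrpc": "2.0", "id": request["id"], **body}


server = HandshakeServer()
too_early = server.handle({"jsonrpc": "2.0", "id": 1, "method": "tools/list"})
init_result = server.handle({
    "jsonrpc": "2.0",
    "id": 2,
    "method": "initialize",
    "params": {
        "protocolVersion": "2025-11-25",
        "capabilities": {},
        "clientInfo": {"name": "demo-client", "version": "0.1.0"},  # hypothetical
    },
})
no_reply = server.handle({"jsonrpc": "2.0", "method": "notifications/initialized"})
tools = server.handle({"jsonrpc": "2.0", "id": 3, "method": "tools/list"})
```

The same tools/list request is rejected before the handshake and answered after it.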

Message Types and Flow

MCP supports various message types that flow in both directions:

Chart of MCP message types between client and server: client-initiated request/result pairs like Call Tool Request → Call Tool Result, server-initiated pairs like Create Message Request and List Roots Request, plus one-way notifications from each side that don't require a response

The key insight is that some messages require responses (requests → results) while others don't (notifications). Once the handshake is complete, both the client and the server can initiate communication at any time.
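
MCP messages follow JSON-RPC 2.0, so you can tell the types apart by which fields are present. A minimal sketch, assuming each message is already parsed and well formed; the classify helper is hypothetical, and most params are left out for brevity.

```python
from typing import Any


def classify(message: dict[str, Any]) -> str:
    """Hypothetical helper: name the JSON-RPC message type from its fields."""
    if "method" in message:
        # An id means the sender expects a response.
        return "request" if "id" in message else "notification"
    if "result" in message:
        return "result"
    if "error" in message:
        return "error"
    raise ValueError("not a JSON-RPC message")


examples = [
    # Client-initiated Call Tool Request (params omitted).
    {"jsonrpc": "2.0", "id": 1, "method": "tools/call"},
    # Call Tool Result, matched to its request by id.
    {"jsonrpc": "2.0", "id": 1, "result": {"content": []}},
    # Server-initiated List Roots Request.
    {"jsonrpc": "2.0", "id": 7, "method": "roots/list"},
    # One-way notification.
    {"jsonrpc": "2.0", "method": "notifications/initialized"},
]

kinds = [classify(message) for message in examples]
print(kinds)  # ['request', 'result', 'request', 'notification']
```

Nothing in the check depends on who sent the message, so the client and the server can use the same logic for whatever they receive.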

Four Communication Scenarios

Any transport needs to handle four communication patterns. With stdio, each one maps onto one of the server's two streams:

Diagram titled "How can we implement each of these with stdio?" listing four patterns - initial request from client to server, response from server to client, initial request from server to client, and response from client to server - next to an MCP client connected to an MCP server's stdin and stdout

  • Client → Server request: Client writes to the server's stdin
  • Server → Client response: Server writes to its stdout
  • Server → Client request: Server writes to its stdout
  • Client → Server response: Client writes to the server's stdin

The beauty of the stdio transport is its simplicity: each direction has its own channel, so either party can start an exchange at any time.
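
All four patterns can show up in a single exchange, for example when a server needs the client's roots in order to finish a tool call. This is a sketch, assuming a scripted stand-in server (SERVER_CODE) and skipping the handshake for brevity. The tool count_roots, the request id s1, and the root URI are hypothetical.

```python
import json
import subprocess
import sys

# Hypothetical scripted server: asks the client for its roots mid-call.
SERVER_CODE = """
import json, sys
def send(message): print(json.dumps(message), flush=True)
def receive(): return json.loads(sys.stdin.readline())
call = receive()
send({"jsonrpc": "2.0", "id": "s1", "method": "roots/list"})
roots = receive()["result"]["roots"]
content = [{"type": "text", "text": f"{len(roots)} root(s)"}]
send({"jsonrpc": "2.0", "id": call["id"], "result": {"content": content}})
"""

log = []
with subprocess.Popen(
    [sys.executable, "-c", SERVER_CODE],
    stdin=subprocess.PIPE,
    stdout=subprocess.PIPE,
    encoding="utf-8",
) as server:

    def send(message: dict) -> None:
        server.stdin.write(json.dumps(message) + "\n")
        server.stdin.flush()

    # Hypothetical tool name.
    send({"jsonrpc": "2.0", "id": 1, "method": "tools/call",
          "params": {"name": "count_roots", "arguments": {}}})
    log.append("client request (stdin)")

    # Read until our response arrives, answering server requests on the way.
    while True:
        message = json.loads(server.stdout.readline())
        if "method" in message:
            # Assumption: this scripted server only ever sends roots/list.
            log.append("server request (stdout)")
            roots = [{"uri": "file:///tmp/project"}]  # hypothetical root
            send({"jsonrpc": "2.0", "id": message["id"], "result": {"roots": roots}})
            log.append("client response (stdin)")
        elif message["id"] == 1:
            log.append("server response (stdout)")
            break

answer = message["result"]["content"][0]["text"]
print(answer)  # prints "1 root(s)"
```

The client can't assume that the next line on stdout is the answer to its own request. It has to inspect each message, because requests and responses share the same stream.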

Why This Matters

The stdio transport matters because it represents the "ideal" case, where bidirectional communication is seamless. When we move to other transports like HTTP, we'll hit limitations: the server cannot always initiate requests to the client. Stdio gives us a baseline for what full MCP communication looks like before we tackle those constraints.

For development and testing, the stdio transport is an excellent fit. For production deployments where the client and server need to run on different machines, you'll need another transport, each with its own trade-offs.