The streamable HTTP transport lets MCP clients connect to remotely hosted servers over HTTP. Unlike the standard I/O transport, which requires the client and server to run on the same machine, this transport makes it possible to host public MCP servers that anyone can access.

[Figure: The MCP client on your computer and the MCP server on a remote machine, communicating in both directions over the streamable HTTP transport.]

However, there's an important caveat: some configuration settings can significantly limit your MCP server's functionality. If your application works perfectly with the standard I/O transport locally but breaks when deployed with the HTTP transport, these settings are the likely culprit.

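[Figure: The MCP client and a remote MCP server exchange JSON over HTTP, which makes it challenging to support all four communication patterns: client requests, server responses, server-initiated requests, and client responses.]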

Configuration Settings That Matter

Two key settings control how the streamable HTTP transport behaves:

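  • stateless_http - Controls whether the server keeps session state between requests; when true, each request is handled independently
  • json_response - Controls the response format; when true, the server answers with a single JSON body instead of a stream of messages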

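By default, both settings are false, but certain deployment scenarios may force you to set them to true (for example, running several server instances behind a load balancer, where consecutive requests can reach different instances). When enabled, these settings can break core functionality like progress notifications, logging, and server-initiated requests.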
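
To show where these settings live, here is a minimal configuration sketch. It assumes the server is built with the FastMCP class from the official MCP Python SDK, and the server name "demo-server" is a hypothetical placeholder.

```python
# Assumption: the official MCP Python SDK (package "mcp") is installed.
from mcp.server.fastmcp import FastMCP

mcp = FastMCP(
    "demo-server",         # Hypothetical server name
    stateless_http=False,  # Default: keep session state between requests
    json_response=False,   # Default: allow streamed responses
)

if __name__ == "__main__":
    # Serve over streamable HTTP instead of standard I/O
    mcp.run(transport="streamable-http")
```

Writing both values out explicitly, even when they match the defaults, makes it easier to spot a deployment that has switched one of them to True.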

The HTTP Communication Challenge

To understand why these limitations exist, we need to review how HTTP communication works. In standard HTTP:

[Figure: An HTTP client sends a POST to https://my-server.com/api and the server responds. This applies to all HTTP requests, not just MCP.]

  • Clients can easily initiate requests to servers (the server has a known URL)
  • Servers can easily respond to these requests
  • Servers cannot easily initiate requests to clients (clients don't have known URLs)
  • Client responses to server requests become problematic (the server's request has to reach the client before there is anything to answer)

[Figure: The server does not know the address of the client. This applies to all HTTP requests, not just MCP.]
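
You can see this asymmetry without MCP at all. The following is a small sketch using only the Python standard library; the local address, the /api path, and the names EchoHandler, can_connect, and demo are hypothetical. The server listens on a known port, while the only thing it learns about the client is a temporary outbound port that nothing is listening on.

```python
import http.client
import json
import socket
import threading
from http.server import BaseHTTPRequestHandler, HTTPServer


class EchoHandler(BaseHTTPRequestHandler):  # Hypothetical demo handler
    def do_POST(self):
        length = int(self.headers["Content-Length"])
        payload = json.loads(self.rfile.read(length))
        # client_address holds the source address and port of this connection
        body = json.dumps(
            {"echo": payload, "peer_port": self.client_address[1]}
        ).encode()
        self.send_response(200)
        self.send_header("Content-Type", "application/json")
        self.send_header("Content-Length", str(len(body)))
        self.end_headers()
        self.wfile.write(body)

    def log_message(self, format, *args):
        pass  # Silence per-request logging


def can_connect(port):
    """Return True if something accepts TCP connections on this local port."""
    try:
        socket.create_connection(("127.0.0.1", port), timeout=1).close()
        return True
    except OSError:
        return False


def demo():
    server = HTTPServer(("127.0.0.1", 0), EchoHandler)  # Port 0: pick a free port
    threading.Thread(target=server.serve_forever, daemon=True).start()
    try:
        # Client to server: easy, because the server's address is known
        conn = http.client.HTTPConnection("127.0.0.1", server.server_port, timeout=5)
        conn.request("POST", "/api", body=json.dumps({"hello": "server"}))
        reply = json.loads(conn.getresponse().read())
        conn.close()
        return {
            "echo": reply["echo"],
            "server_reachable": can_connect(server.server_port),
            # Server to client: the client never listened on its outbound port
            "client_reachable": can_connect(reply["peer_port"]),
        }
    finally:
        server.shutdown()
        server.server_close()


if __name__ == "__main__":
    print(demo())
```

On a real network, NAT and firewalls usually make the client even harder to reach than in this local example.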

MCP Message Types Affected

This HTTP limitation impacts specific MCP communication patterns. The following message types become difficult to implement with plain HTTP:

  • Server-initiated requests: Create Message requests, List Roots requests
  • Notifications: Progress notifications, Logging notifications, Initialized notifications, Cancelled notifications
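
One way to reason about this is to look at who sends a message and what kind of JSON-RPC message it is. The sketch below assumes "plain HTTP" means one POST followed by one JSON reply. The method names come from the MCP specification, while the helper functions and the easy/hard/depends labels are hypothetical.

```python
def kind(message):
    """Classify a JSON-RPC message by the fields it carries."""
    if "method" not in message:
        return "response"
    return "request" if "id" in message else "notification"


def plain_http_fit(sender, message):
    """Hypothetical rating, assuming one POST followed by one JSON reply."""
    if sender == "client":
        # A client can always POST, but a response only makes sense
        # if the server's request reached the client in the first place
        return "depends" if kind(message) == "response" else "easy"
    # A server can only fill in the reply to a POST it has received
    return "easy" if kind(message) == "response" else "hard"


# Fields such as "jsonrpc" and "params" are omitted for brevity
EXAMPLES = [
    ("client", {"id": 1, "method": "tools/call"}),
    ("server", {"id": 1, "result": {}}),
    ("server", {"id": 2, "method": "sampling/createMessage"}),
    ("client", {"id": 2, "result": {}}),
    ("server", {"id": 3, "method": "roots/list"}),
    ("server", {"method": "notifications/progress"}),
    ("server", {"method": "notifications/message"}),  # Logging
    ("server", {"method": "notifications/cancelled"}),
]

if __name__ == "__main__":
    for sender, message in EXAMPLES:
        label = message.get("method", "(response)")
        print(f"{sender:6} {label:26} {plain_http_fit(sender, message)}")
```

Under this model, direction is what matters: the same notification type can be easy when the client sends it and hard when the server does.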

These are exactly the features that break when you enable the restrictive HTTP settings. Progress bars disappear, logging stops working, and server-initiated sampling requests fail.
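
A toy model helps explain why sampling depends on session state. The client's answer to a server-initiated request arrives in a separate POST, so the server has to remember what it asked. ToyServer and its methods are hypothetical and are not part of any SDK; the model assumes a stateless server discards its state after every request.

```python
class ToyServer:
    """Hypothetical model of session handling, not a real MCP server."""

    def __init__(self, stateless_http):
        self.stateless_http = stateless_http
        self.sessions = {}  # session ID -> {request ID: method name}

    def _pending(self, session_id):
        if self.stateless_http:
            return {}  # Assumption: fresh state that is never stored
        return self.sessions.setdefault(session_id, {})

    def send_request(self, session_id, request_id, method):
        """Record a server-initiated request and return it for delivery."""
        self._pending(session_id)[request_id] = method
        return {"jsonrpc": "2.0", "id": request_id, "method": method}

    def receive_response(self, session_id, message):
        """Handle a later POST; True if it matches a pending request."""
        return self._pending(session_id).pop(message["id"], None) is not None


def sampling_round_trip(stateless_http):
    server = ToyServer(stateless_http)
    request = server.send_request("session-a", 1, "sampling/createMessage")
    reply = {"jsonrpc": "2.0", "id": request["id"], "result": {}}
    return server.receive_response("session-a", reply)


if __name__ == "__main__":
    print(sampling_round_trip(stateless_http=False))  # True
    print(sampling_round_trip(stateless_http=True))   # False
```

In the stateless case the toy server keeps no record of the request, so the round trip fails. With stateless_http=True, clients don't get session IDs, and server-to-client requests, including sampling, are not available.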

The Streamable HTTP Solution

The streamable HTTP transport works around HTTP's limitations with Server-Sent Events (SSE): the client opens the connection, and the server keeps the response open so it can stream its own messages back. This comes with trade-offs. When you're forced to use stateless_http=True or json_response=True, you're telling the transport to operate within HTTP's constraints rather than work around them.

[Figure: The four communication patterns, with check marks on client requests and server responses, a cross on server-initiated requests, and a question mark on client responses.]
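
To illustrate what json_response gives up, the sketch below encodes the same tool call in two ways: as a Server-Sent Events (SSE) stream and as a single JSON body. The functions run_tool, encode_response, and decode_response are hypothetical, and the sketch assumes that messages which don't fit in the single JSON reply are simply dropped.

```python
import json


def run_tool(request_id, progress_token):
    """Hypothetical tool call: two progress updates, then the result."""
    for step in (1, 2):
        yield {
            "jsonrpc": "2.0",
            "method": "notifications/progress",
            "params": {"progressToken": progress_token, "progress": step, "total": 2},
        }
    yield {
        "jsonrpc": "2.0",
        "id": request_id,
        "result": {"content": [{"type": "text", "text": "done"}]},
    }


def encode_response(messages, json_response):
    """Return (content type, body) for the reply to one POST."""
    if json_response:
        # Assumption: only the final response fits, so notifications are dropped
        final = next(m for m in messages if "method" not in m)
        return "application/json", json.dumps(final)
    # SSE: each message is one event, terminated by a blank line.
    # A real server would write each event as soon as it is produced.
    events = (f"data: {json.dumps(m)}\n\n" for m in messages)
    return "text/event-stream", "".join(events)


def decode_response(content_type, body):
    """Recover the messages the client sees (single-line data fields only)."""
    if content_type == "application/json":
        return [json.loads(body)]
    prefix = "data: "
    return [
        json.loads(line[len(prefix):])
        for line in body.splitlines()
        if line.startswith(prefix)
    ]


if __name__ == "__main__":
    for flag in (False, True):
        seen = decode_response(*encode_response(run_tool(1, "token-1"), flag))
        print(f"json_response={flag}: {len(seen)} message(s)")
```

With streaming, the client sees both progress updates and the result; with a single JSON body, it sees only the result.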

Understanding these limitations helps you make informed decisions about:

  • Which transport to use for different deployment scenarios
  • How to design your MCP server to gracefully handle HTTP constraints
  • When to accept reduced functionality for the benefits of remote hosting

The key is to know that these restrictions exist and to plan your MCP server architecture accordingly. If your application relies heavily on server-initiated requests or real-time notifications, you may need to reconsider your transport choice or implement alternative communication patterns.
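
One possible alternative is polling, where the client asks for progress instead of waiting for the server to push it. This is a minimal sketch of that pattern: start_job and get_status are hypothetical functions you might expose as tools, wait_for is a hypothetical client-side helper, and the in-memory dictionary stands in for whatever job store you would really use.

```python
import threading
import time
import uuid

# Assumption: a stand-in for shared storage such as a database
_jobs = {}
_lock = threading.Lock()


def _work(job_id, steps):
    """Simulate background work and record progress after each step."""
    for step in range(1, steps + 1):
        time.sleep(0.01)
        with _lock:
            _jobs[job_id]["progress"] = step


def start_job(steps):
    """Hypothetical tool: start the work and return a job ID immediately."""
    job_id = uuid.uuid4().hex
    with _lock:
        _jobs[job_id] = {"progress": 0, "total": steps}
    threading.Thread(target=_work, args=(job_id, steps), daemon=True).start()
    return job_id


def get_status(job_id):
    """Hypothetical tool: return a copy of the job's current progress."""
    with _lock:
        return dict(_jobs[job_id])


def wait_for(job_id, interval=0.02, timeout=5.0):
    """Client side: poll until the job finishes or the timeout expires."""
    deadline = time.monotonic() + timeout
    while time.monotonic() < deadline:
        status = get_status(job_id)
        if status["progress"] >= status["total"]:
            return status
        time.sleep(interval)
    raise TimeoutError(f"job {job_id} did not finish in time")


if __name__ == "__main__":
    print(wait_for(start_job(steps=5)))  # {'progress': 5, 'total': 5}
```

Every message in this pattern is a client request followed by a server response, so it fits plain HTTP. The cost is extra requests and delayed updates, and with multiple server instances the job store has to be shared so that any instance can answer a status check.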